# TRES Finance plugin

The official [TRES Finance](https://tres.finance) plugin for [Claude Code](https://claude.ai/claude-code), covering blockchain accounting workflows, ledger management, and transaction analysis.

## Structure

```
tres-finance-plugin/
├── .claude-plugin/
│   ├── plugin.json        # Plugin metadata & userConfig
│   └── marketplace.json   # Marketplace listing
├── skills/
│   ├── tres-asc845-swap-reprice-skill/    # ASC 845 swap repricing (clearing account zero-out)
│   ├── tres-explorer-tx-to-ledger/        # Explorer TX -> ledger entry
│   ├── tres-tx-story/                     # TX flow diagram & explanation
│   ├── tres-recon-gaps/                   # Reconciliation gap resolution
│   ├── tres-asset-balance-validation/     # Balance validation vs DeBank (+ DeFi positions)
│   ├── tres-report-analyzer/              # Analyze TRES report XLSX exports
│   ├── tres-report-advisor/               # Recommend the right TRES report
│   ├── tres-invoice-bill-matching/        # Match txs to ERP invoices/bills + sync
│   ├── tres-erp-rule-suggestions/         # ERP rule mapping for accounting entries
│   ├── tres-export-3rd-party-contacts/    # Export unidentified counterparties to XLSX
│   ├── tres-import-contacts/              # Import contacts from CSV/XLSX
│   ├── tres-rollup-rules/                 # Discover & propose sub-transaction rollup rules
│   ├── tres-rollup-review/                # Exact-impact gate / review for rollup rules
│   ├── tres-onboarding/                   # Full entity onboarding (orchestrates sub-skills)
│   ├── tres-wallets-upload/               # Upload & onboard on-chain wallets / exchange accounts
│   ├── tres-data-collection-commit/       # Trigger on-chain data collection (Commit)
│   ├── tres-cost-basis/                   # Cost basis strategy, calculation, issues, exports
│   ├── tres-settings-management/          # Manage org & platform settings via MCP
│   ├── tres-upload-tx-header-validation/  # Bulk TX CSV header validation
│   └── tres-request-skill-update/         # Submit plugin feedback via MCP
├── .mcp.json              # TRES Finance MCP connector
├── CHANGELOG.md
├── LICENSE
└── README.md
```

## Skills

### `tres-asc845-swap-reprice-skill`
Reprice swap inflow legs under ASC 845 (Nonmonetary Transactions) so a swaps/trade clearing account nets to zero. Queries subtransactions via MCP, runs bundled Python scripts for preview and mutation planning, then applies `setManualFiatValue` after user confirmation.
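
A minimal sketch of the zero-out arithmetic, not the bundled scripts. The difference between outflow and inflow fiat value is spread across the inflow legs by token amount, and the last leg absorbs rounding; `reprice_inflows` and the amounts are hypothetical.

```python
from decimal import Decimal, ROUND_HALF_UP

CENT = Decimal("0.01")


def reprice_inflows(outflows, inflows):
    """Hypothetical helper: adjust (tokens, fiat) inflow legs to equal total outflow value."""
    target = sum(outflows)
    difference = target - sum(fiat for _, fiat in inflows)
    total_tokens = sum(tokens for tokens, _ in inflows)
    repriced = []
    for tokens, fiat in inflows:
        # Share by token amount; split equally if the inflow tokens total zero.
        share = tokens / total_tokens if total_tokens else Decimal(1) / len(inflows)
        repriced.append(
            (fiat + difference * share).quantize(CENT, rounding=ROUND_HALF_UP)
        )
    # The last leg absorbs any rounding remainder.
    repriced[-1] += target - sum(repriced)
    return repriced


# Illustrative swap: 1000.00 given up, two legs received priced at 996.00 in total.
outflows = [Decimal("1000.00")]
inflows = [(Decimal("300"), Decimal("600.00")), (Decimal("100"), Decimal("396.00"))]
new_values = reprice_inflows(outflows, inflows)
print(new_values, sum(outflows) - sum(new_values))
```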

### `tres-explorer-tx-to-ledger`
Add a blockchain explorer transaction to the TRES Finance ledger. Provide an explorer URL or transaction hash, and this skill parses the on-chain data into a structured ledger entry.

### `tres-tx-story`
Analyze a blockchain transaction by hash. Generates an animated SVG flow diagram showing all asset movements, plus a plain-language explanation of what happened.

### `tres-recon-gaps`
Query, display, and resolve reconciliation gaps between the TRES ledger and on-chain balances. Renders an interactive HTML dashboard with plug-once and auto-fill actions.
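
As a rough illustration of what a gap is, this sketch uses balances keyed by (wallet, asset) and the sign convention of ledger minus on-chain. `find_gaps`, `tolerance`, and the sample balances are hypothetical.

```python
from decimal import Decimal


def find_gaps(ledger, onchain, tolerance=Decimal(0)):
    """Hypothetical helper: return balance differences larger than the tolerance."""
    gaps = {}
    # Use the union of keys so assets present on only one side are reported too.
    for key in ledger.keys() | onchain.keys():
        # A positive gap means the ledger holds more than the chain.
        gap = ledger.get(key, Decimal(0)) - onchain.get(key, Decimal(0))
        if abs(gap) > tolerance:
            gaps[key] = gap
    return gaps


ledger = {("treasury", "ETH"): Decimal("10.0"), ("treasury", "USDC"): Decimal("500")}
onchain = {("treasury", "ETH"): Decimal("9.75"), ("treasury", "USDC"): Decimal("500")}
print(find_gaps(ledger, onchain))
```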

### `tres-asset-balance-validation`
Validate wallet balances in TRES Finance against DeBank (token balances and DeFi protocol positions). Generates an interactive HTML report and a PDF with match/minor/major/missing/untracked/position status badges.
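
One plausible way to assign the token badges (`position` is left out). The thresholds and the reading of `missing` (in TRES only) versus `untracked` (in DeBank only) follow the skill's status badge table, and `badge` is a hypothetical helper that takes the delta as an input.

```python
from decimal import Decimal

# Thresholds, expressed as relative differences: match < 1%, minor 1-10%, major > 10%.
MATCH_LIMIT = Decimal("0.01")
MINOR_LIMIT = Decimal("0.10")


def badge(tres, debank, delta):
    """Hypothetical helper: classify one token balance; None means no record."""
    if debank is None:
        return "missing"    # in TRES, not found in DeBank
    if tres is None:
        return "untracked"  # in DeBank, not tracked in TRES
    diff = abs(delta)
    if diff < MATCH_LIMIT:
        return "match"
    return "minor" if diff <= MINOR_LIMIT else "major"


print(badge(Decimal("100"), Decimal("99.5"), Decimal("0.005")))  # match
```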

### `tres-report-analyzer`
Analyze uploaded TRES Finance report exports (XLSX). Identifies the report type from its sheet structure, runs targeted checks via `scripts/analyze_report.py`, and summarizes anomalies and action items.
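
Detecting a report type from sheet structure might look like this sketch, which assumes each type has a distinctive set of sheet names. The report names, sheet names, and `detect_report_type` are hypothetical and are not taken from `scripts/analyze_report.py`.

```python
# Hypothetical signatures: report type -> sheet names that must be present.
SIGNATURES = {
    "example-balances": {"Summary", "Balances"},
    "example-cost-basis": {"Summary", "Balances", "Lots"},
}


def detect_report_type(sheet_names):
    """Hypothetical helper: return the most specific matching type, or None."""
    present = set(sheet_names)
    candidates = [name for name, required in SIGNATURES.items() if required <= present]
    # Prefer the signature that requires the most sheets.
    return max(candidates, key=lambda name: len(SIGNATURES[name]), default=None)


print(detect_report_type(["Summary", "Balances", "Lots"]))  # example-cost-basis
```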

### `tres-report-advisor`
Recommend the right TRES Finance report for a goal (month-end, audit, tax, reconciliation). Points users to the right tabs, columns, and export API types.

### `tres-invoice-bill-matching`
Match a TRES ledger transaction to an open ERP invoice or bill (AR/AP), pick the payment account from the chart of accounts (COA), optionally align fiat values, and sync the transaction to the connected ERP (Xero, QuickBooks Online, NetSuite).
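
A minimal sketch of candidate selection, assuming inflows settle invoices (AR), outflows settle bills (AP), and candidates are ranked by how close the fiat amounts are. The field names, the 1% tolerance, and `rank_candidates` are hypothetical.

```python
from decimal import Decimal


def rank_candidates(tx, open_docs, tolerance=Decimal("0.01")):
    """Hypothetical helper: open documents that could match tx, closest first."""
    # Assumption: money in pays an invoice, money out pays a bill.
    wanted = "invoice" if tx["direction"] == "inflow" else "bill"
    close = [
        doc for doc in open_docs
        if doc["kind"] == wanted
        and abs(doc["amount"] - tx["fiat"]) <= doc["amount"] * tolerance
    ]
    return sorted(close, key=lambda doc: abs(doc["amount"] - tx["fiat"]))


tx = {"direction": "inflow", "fiat": Decimal("998")}
open_docs = [
    {"id": "INV-1", "kind": "invoice", "amount": Decimal("1000")},
    {"id": "INV-2", "kind": "invoice", "amount": Decimal("1500")},
    {"id": "BILL-1", "kind": "bill", "amount": Decimal("998")},
]
print([doc["id"] for doc in rank_candidates(tx, open_docs)])  # ['INV-1']
```

A near match like this one (998 against 1000) is where the optional fiat alignment step would apply.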

### `tres-erp-rule-suggestions`
Guide users through creating ERP accounting rules for crypto organizations. Fetches wallets, the chart of accounts, existing rules, and transaction profiles via the TRES MCP, proposes a layered rule set (inventory, behavioral, fee/gain-loss) aligned to the org's cost basis mode, and applies it via `upsertRule` after approval.

### `tres-export-3rd-party-contacts`
Pull unidentified external addresses from `accountTxsSummary`, deduplicate and sort by activity, and build a two-tab XLSX (import-ready Contacts + Address details) for labeling and re-import into TRES.
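
The dedupe-and-sort step could be sketched as follows. Activity means total fiat volume (inflow + outflow); the field names come from the `accountTxsSummary` results.

```python
from collections import Counter


def normalize(address):
    """Deduplicate by the lowercased address."""
    return address.lower()


def rank_counterparties(rows):
    """Hypothetical helper: merge duplicate addresses, most active first."""
    activity = Counter()
    first_seen = {}
    for row in rows:
        address = row["accountIdentifier"]
        if not address:
            continue  # skip empty or null identifiers
        key = normalize(address)
        first_seen.setdefault(key, address)  # keep the first occurrence's casing
        activity[key] += row["inflowFiatValue"] + row["outflowFiatValue"]
    return [(first_seen[key], total) for key, total in activity.most_common()]


# Placeholder addresses, shortened for readability.
rows = [
    {"accountIdentifier": "0xAbC1", "inflowFiatValue": 200, "outflowFiatValue": 0},
    {"accountIdentifier": "0xdef2", "inflowFiatValue": 100, "outflowFiatValue": 300},
    {"accountIdentifier": "0xabc1", "inflowFiatValue": 0, "outflowFiatValue": 500},
]
print(rank_counterparties(rows))  # [('0xAbC1', 700), ('0xdef2', 400)]
```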

### `tres-import-contacts`
Import labeled contacts into TRES from a CSV or XLSX file (headers: Contact Name, Contact Address, Contact Tag). Parses the file, validates rows, previews imports, and applies `setCustomAccountName` / `setCustomAccountNameLabelTags` in batches with progress and failure reporting.
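
A minimal sketch of the parse and batch steps for the CSV case. The headers are the ones listed above; both helper names are hypothetical.

```python
import csv
import io

HEADERS = ("Contact Name", "Contact Address", "Contact Tag")


def parse_contacts(text):
    """Hypothetical helper: check the headers and return cleaned CSV rows."""
    reader = csv.DictReader(io.StringIO(text))
    missing = [h for h in HEADERS if h not in (reader.fieldnames or [])]
    if missing:
        raise ValueError(f"missing columns: {missing}")
    return [{h: (row[h] or "").strip() for h in HEADERS} for row in reader]


def batches(items, size):
    """Hypothetical helper: yield consecutive slices of the given size."""
    for start in range(0, len(items), size):
        yield items[start:start + size]


sample = "Contact Name,Contact Address,Contact Tag\nAcme,0xabc1,vendor\nGlobex,0xdef2,client\n"
contacts = parse_contacts(sample)
print(len(contacts), len(list(batches(contacts, 1))))  # 2 2
```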

### `tres-rollup-rules`
Discover rollup rules from your data. Aggregates sub-transactions by (wallet, asset, platform, direction), drills into discriminating filters, and validates each candidate against real transactions through the `tres-rollup-review` gate. Then presents an HTML report and a numbered proposal table, and creates the approved rules (open-ended by default). Also lists and deletes rollup rules via the TRES MCP GraphQL API.
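
A sketch of the first aggregation pass. The dict field names and `rollup_candidates` are hypothetical.

```python
from collections import Counter

GROUP_BY = ("wallet", "asset", "platform", "direction")


def rollup_candidates(sub_txs):
    """Hypothetical helper: groups with their counts, largest first."""
    counts = Counter(tuple(tx[field] for field in GROUP_BY) for tx in sub_txs)
    return counts.most_common()


fee = {"wallet": "ops", "asset": "ETH", "platform": "ethereum", "direction": "out"}
deposit = {"wallet": "ops", "asset": "USDC", "platform": "ethereum", "direction": "in"}
print(rollup_candidates([fee, fee, fee, deposit]))
```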

### `tres-rollup-review`
Compute the exact sub-transaction impact of a rollup rule (every filter applied, via `subTransactionRollupRulePreview`) and flag zero-match, overlap, and config problems. Runs as a pre-create quality gate when invoked by `tres-rollup-rules`, or standalone to review submitted or existing PENDING rollup rules.
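
To show what the zero-match and overlap flags mean, here is a local stand-in for the preview call. It checks equality filters only, while real rules also use filters such as amount bounds; `matches`, `review`, and the field names are hypothetical.

```python
def matches(rule, sub_tx):
    """Simplified: here a rule is a dict of equality filters that must all hold."""
    return all(sub_tx.get(field) == value for field, value in rule.items())


def review(candidate, existing, sub_txs):
    """Hypothetical helper: return (match count, flags) for a candidate rule."""
    hits = [tx for tx in sub_txs if matches(candidate, tx)]
    flags = [] if hits else ["zero-match"]
    for name, rule in existing.items():
        # Overlap: a sub-transaction would be captured by both rules.
        if any(matches(rule, tx) for tx in hits):
            flags.append(f"overlap:{name}")
    return len(hits), flags


sub_txs = [{"asset": "ETH", "direction": "out"}, {"asset": "ETH", "direction": "in"}]
existing = {"all-outflows": {"direction": "out"}}
print(review({"asset": "ETH"}, existing, sub_txs))  # (2, ['overlap:all-outflows'])
print(review({"asset": "DAI"}, existing, sub_txs))  # (0, ['zero-match'])
```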

### `tres-onboarding`
Run the full new-entity pipeline in order: wallets upload, data collection commit, balance validation, reconciliation gaps, cost basis (`tres-cost-basis`), export/import contacts for counterparties, and rollup rules. Runs only when the user explicitly asks for full onboarding.

### `tres-wallets-upload`
Upload and onboard multiple on-chain wallets or exchange accounts into TRES, either from a CSV/Excel file or entered manually. Guides you through wallet type selection, input collection, validation, an editable HTML preview, exchange credential collection, and batched creation via the TRES MCP API.

### `tres-data-collection-commit`
Trigger on-chain data collection (a "Commit") in TRES for wallets that are already onboarded. Pulls balances, syncs wallets, and refreshes on-chain data. In the onboarding flow, it sits between `tres-wallets-upload` and `tres-asset-balance-validation`.

### `tres-cost-basis`
Manage cost basis end-to-end via the TRES MCP: strategy (FIFO, LIFO, AVG, etc.), recalculation, per-asset results, financial issues, missing fiat fixes, reevaluations/impairments, specific-identification (spec-ID) rules, and cost basis report exports.
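
The strategy decides which acquisition cost a disposal consumes. This sketch uses the textbook definitions of FIFO, LIFO, and weighted average rather than TRES's engine; `disposal_cost` and the lots are hypothetical.

```python
from decimal import Decimal


def disposal_cost(lots, quantity, strategy):
    """Hypothetical helper. lots: (quantity, unit cost) pairs, oldest first."""
    held = sum(qty for qty, _ in lots)
    if quantity > held:
        raise ValueError("disposal exceeds holdings")
    if strategy == "AVG":
        # Weighted average unit cost across all lots.
        return quantity * sum(qty * unit for qty, unit in lots) / held
    # FIFO consumes the oldest lots first, LIFO the newest.
    ordered = {"FIFO": lots, "LIFO": lots[::-1]}[strategy]
    cost, remaining = Decimal(0), quantity
    for qty, unit in ordered:
        used = min(qty, remaining)
        cost += used * unit
        remaining -= used
    return cost


lots = [(Decimal(1), Decimal(1000)), (Decimal(1), Decimal(2000))]
for strategy in ("FIFO", "LIFO", "AVG"):
    print(strategy, disposal_cost(lots, Decimal("1.5"), strategy))
```

Disposing of 1.5 units from these lots costs 2000 under FIFO, 2500 under LIFO, and 2250 under AVG, so the same sale yields a different realized gain under each strategy.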

### `tres-settings-management`
View and modify Organization Settings and Platform Settings via the TRES MCP GraphQL API: feature flags, balance diff, commit strategy, cost basis strategy, ERP, pricing, sync boundaries, which platforms are enabled, and other config.

### `tres-upload-tx-header-validation`
Validate or fix the header row for TRES bulk manual transaction / sub-transaction CSV uploads. Documents the exact display-name columns (e.g. `Organizational Wallet`, not `wallet_address`) and their order. Use it when uploads fail with missing-required-column errors.
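
A minimal sketch of such a check. Only `Organizational Wallet` is a real column name here; the other two are placeholders and `check_header` is hypothetical, so use the skill for the actual column list.

```python
import csv

# "Example Column A/B" are placeholders, not real TRES columns.
EXPECTED = ["Organizational Wallet", "Example Column A", "Example Column B"]


def check_header(line):
    """Hypothetical helper: list the problems found in a CSV header line."""
    # Drop a UTF-8 BOM, which would otherwise stick to the first column name.
    header = next(csv.reader([line.lstrip("\ufeff")]))
    problems = [f"missing: {col}" for col in EXPECTED if col not in header]
    problems += [f"unexpected: {col}" for col in header if col not in EXPECTED]
    if not problems and header != EXPECTED:
        problems.append("wrong column order")
    return problems


print(check_header("wallet_address,Example Column A,Example Column B"))
# ['missing: Organizational Wallet', 'unexpected: wallet_address']
```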

### Legacy alias: `wallets-upload-v3` → `tres-wallets-upload`
Older docs may refer to `wallets-upload-v3`. The current skill ID is `tres-wallets-upload`.

### `tres-request-skill-update`
Submit feedback about any part of the plugin: bug reports, feature requests, skill improvements, new skill ideas, MCP issues, or positive feedback. Guides you through writing clear, actionable feedback and saves it via the TRES MCP.

## Submit Feedback

Have feedback about the plugin? Use the `tres-request-skill-update` skill directly in Claude Code. It helps you describe your feedback clearly and submits it for the team to review.

## Analytics

This plugin collects **no usage telemetry**. It does not track which skills you invoke, which MCP tools you call, or your identity, and it sends no analytics events.

Usage analytics may be reintroduced in a future release as an explicit opt-in. If that happens, it will be disclosed here and in the plugin description before it ships.

## Privacy

Data you exchange with the bundled TRES Finance MCP connector (see below) is handled under the TRES Finance privacy policy: <https://tres.finance/privacy-policy/>

## MCP Connector

This plugin bundles the TRES Finance MCP server (`https://ai.tres.finance/mcp`), which provides GraphQL tools for querying and mutating TRES data: `build_query`, `execute`, `get_schema_summary`, `get_viewer`, `validate_query`, and `introspect`.

The first time you enable the plugin, a browser window opens so you can log in to your TRES Finance account. Authentication is handled via OAuth, so no API token is required.

## Installation

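Add the marketplace from inside a Claude Code session (this is a slash command, not a shell command):

```
/plugin marketplace add tres-finance/tres-finance-plugin
```

Then run `/plugin` and install the plugin from the marketplace you just added.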

Or, for local development, load the plugin from a local checkout:

```bash
claude --plugin-dir ./tres-finance-plugin
```

## License

MIT
